# Deal Desk: solution

The finished reference implementation for the workshop: the same app as
`starter/`, with every route handler in `app/api/` fully implemented. See the
[root README](../README.md) for setup and the
[starter README](../starter/README.md) for the exercise walkthrough.

```bash
bun install && bun dev
# open http://localhost:3000
```

## Map

| API call or role | File |
| --- | --- |
| `sessions.list` / `sessions.create` (agent, env, resources, vault) | `app/api/sessions/route.ts` |
| `sessions.retrieve` / `sessions.delete` | `app/api/session/[id]/route.ts` |
| `sessions.events.list` + `events.stream` → SSE | `app/api/stream/[id]/route.ts` |
| Per-thread `threads.events.*` → SSE | `app/api/stream/[id]/thread/[threadId]/route.ts` |
| SSE encoder / dedup / error-event bridge | `lib/sse.ts` |
| `events.send` (`user.message`, `user.define_outcome`) | `app/api/steer/[id]/route.ts` |
| `events.send` (`user.tool_confirmation`) | `app/api/confirm/[id]/route.ts` |
| List sub-agent threads (`threads.list`) for the tab row | `app/api/session/[id]/threads/route.ts` |
| Event → chat message reducer | `lib/chat.ts` |
| Anthropic client + ID lookup from `.env` | `lib/anthropic.ts` |
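
The table describes `lib/sse.ts` as an encoder, dedup, and error-event bridge.
A minimal sketch of those three jobs, not the file's actual code:
`sessions.events.list` and `events.stream` can both deliver the same event, so
it dedupes by event `id`. It marks an `id` as seen only once `processed_at` is
set, because a queued client-sent event such as `user.message` appears on the
stream twice, once with `null` and once with a timestamp. `SessionEvent`,
`sseFrame`, `createSseBridge`, the `stream_error` event name, and the sample
events are hypothetical.

```typescript
// Hypothetical minimal event shape; `processed_at` is null while queued.
interface SessionEvent {
  id?: string;
  type: string;
  processed_at?: string | null;
}

// Hypothetical helper: builds one SSE frame. JSON.stringify escapes newlines,
// so the payload fits on a single `data:` line; the blank line ends the frame.
function sseFrame(payload: unknown, eventName?: string): string {
  const head = eventName ? `event: ${eventName}\n` : "";
  return `${head}data: ${JSON.stringify(payload)}\n\n`;
}

// Hypothetical helper: one bridge per client connection.
function createSseBridge() {
  const seen = new Set<string>();
  return {
    // Returns a frame, or null if a processed event with this id was already sent.
    encode(event: SessionEvent): string | null {
      if (event.id !== undefined) {
        if (seen.has(event.id)) return null;
        if (event.processed_at) seen.add(event.id);
      }
      return sseFrame(event);
    },
    // Turns a thrown value into a named frame the client can listen for.
    encodeError(err: unknown): string {
      const message = err instanceof Error ? err.message : String(err);
      return sseFrame({ message }, "stream_error"); // hypothetical event name
    },
  };
}

// Sample data: "e2" arrives once from the list and again from the stream.
const listed: SessionEvent[] = [
  { id: "e1", type: "user.message", processed_at: "2027-01-05T10:00:00Z" },
  { id: "e2", type: "user.define_outcome", processed_at: "2027-01-05T10:00:01Z" },
];
const streamed: SessionEvent[] = [
  { id: "e2", type: "user.define_outcome", processed_at: "2027-01-05T10:00:01Z" },
  { id: "e3", type: "user.tool_confirmation", processed_at: "2027-01-05T10:00:05Z" },
];

const bridge = createSseBridge();
const sseFrames = [...listed, ...streamed]
  .map((e) => bridge.encode(e))
  .filter((f): f is string => f !== null);

console.log(sseFrames.length); // 3
```

The sketch avoids naming the frame `error` because the browser's `EventSource`
already fires an `error` event for connection failures, and a distinct name
keeps the two cases apart.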
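
The event → chat message reducer listed for `lib/chat.ts` might look roughly
like the following sketch, which is not the file's actual code. Only
`user.message` and `user.define_outcome` come from the table; `ChatEvent`,
`ChatMessage`, and `reduceChat` are hypothetical names for illustration.

```typescript
// Hypothetical, simplified event shape.
interface ChatEvent {
  id: string;
  type: string;
}

// Hypothetical shape of a message the UI renders.
interface ChatMessage {
  id: string;
  role: "user" | "agent";
}

// Hypothetical pure reducer: returns a new array when the event produces a
// message, and the same array when the event type is not rendered as chat.
function reduceChat(messages: ChatMessage[], event: ChatEvent): ChatMessage[] {
  switch (event.type) {
    case "user.message":
      return [...messages, { id: event.id, role: "user" }];
    case "agent.message":
      return [...messages, { id: event.id, role: "agent" }];
    default:
      return messages;
  }
}

// Sample data: the middle event produces no chat message in this sketch.
const chatEvents: ChatEvent[] = [
  { id: "e1", type: "user.message" },
  { id: "e2", type: "user.define_outcome" },
  { id: "e3", type: "agent.message" },
];

const transcript = chatEvents.reduce<ChatMessage[]>(reduceChat, []);
console.log(transcript.map((m) => m.role).join(",")); // user,agent
```

Because the reducer is pure, the same function can fold a whole replayed
history or apply live events one at a time.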

Only the route handlers under `app/api` differ from `starter/`; the UI, `lib/`,
and config are identical. To see the differences, run this from `solution/`:

```bash
diff -ru ../starter/app/api app/api
```
